# shopping-agent/core (package `shopping_agent`)

Everything the shopping agent's three paths share. The turn loops live in
`../runtime-messages-api/` and `../runtime-agent-sdk/`; the hosted path's server is in
`../managed-agents/`. A deployment implements `StorefrontBackend` and constructs a
`ShoppingAgentConfig`; it uses the rest of the package as is.
[`docs/backends.md`](../../docs/backends.md) covers how to map a catalog with options and
variants onto `Product`.
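
A minimal sketch of that mapping, folding flat catalog rows into one family record. The field
names `options`, `variants`, `option_values`, and `variant_of` come from `types.py`;
`ProductSketch` and `family_from_rows` are
hypothetical stand-ins, not the package's API.

```python
from dataclasses import dataclass, field
from typing import Optional


# Hypothetical stand-in for `Product`.
@dataclass
class ProductSketch:
    product_id: str
    title: str
    options: dict[str, list[str]] = field(default_factory=dict)    # set on a family
    variants: list["ProductSketch"] = field(default_factory=list)  # set on a family
    option_values: dict[str, str] = field(default_factory=dict)    # set on a variant
    variant_of: Optional[str] = None                               # set on a variant


# Hypothetical helper: each row is (sku, {option name: chosen value}).
def family_from_rows(
    family_id: str, title: str, rows: list[tuple[str, dict[str, str]]]
) -> ProductSketch:
    family = ProductSketch(product_id=family_id, title=title)
    for sku, values in rows:
        # Collect each option's distinct values in first-seen order.
        for name, value in values.items():
            known = family.options.setdefault(name, [])
            if value not in known:
                known.append(value)
        # Each row becomes a variant that points back at its family.
        family.variants.append(
            ProductSketch(
                product_id=sku, title=title, option_values=dict(values), variant_of=family_id
            )
        )
    return family


tee = family_from_rows(
    "tee",
    "Cotton tee",
    [
        ("tee-s-red", {"size": "S", "color": "red"}),
        ("tee-m-red", {"size": "M", "color": "red"}),
    ],
)
print(tee.options)  # {'size': ['S', 'M'], 'color': ['red']}
```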

| Module | Holds |
|---|---|
| `types.py` | Products (a family record's `options`, its `variants` with `option_values` and `variant_of`), cart, orders, policies, disclosures, `ShoppingSessionContext`, `ShoppingSessionState` |
| `backend.py` | `StorefrontBackend`: 11 required methods, plus `get_account_context`, `get_disclosure`, and `checkout_handoff`; `NotOffered` (one item or seller not served) and `Unavailable` (in the catalog, out of stock) |
| `config.py` | `ShoppingAgentConfig`: capabilities and domain rules, the `enable_*` system switches, cart caps, grounding lexicons |
| `prompt.py` | `build_static_system` (cached) and `build_dynamic_context` (fenced, per request) |
| `tools/registry.py` | The tool contracts, in a fixed order |
| `tools/presentation.py` | Payload schemas for the built-in presentation tools |
| `enrichment.py` | The built-in components joined to session records; partial payloads while streaming |
| `gates.py` | Cart provenance, the options hold (a family is added as one of its variants), quantity caps, the per-session write lock |
| `grounding.py` | The policy, order, and catalog grounding rules, for the earlier models |
| `serialization.py` | The payloads that read tools return |
| `fencing.py`, `memory.py` | The `storefront_data` fence and the extraction prompt |
| `executor.py` | `ShoppingToolExecutor`: one handler per tool over the shared frame; subclass it and pass the subclass as `executor_class` |
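
The four checks listed for `gates.py` could compose roughly as in this sketch. Provenance
means the id was returned by the session's catalog or order reads, and `max_quantity_per_item`
caps the line after the write; `CartGates`, `GateRejected`, the `asyncio.Lock`, and the
dict-shaped records are the sketch's own stand-ins.

```python
import asyncio
from collections import defaultdict


class GateRejected(Exception):
    """Hypothetical error raised when a cart write fails a gate."""


# Hypothetical class; `gates.py` may be organized differently.
class CartGates:
    def __init__(self, max_quantity_per_item: int) -> None:
        self.max_quantity_per_item = max_quantity_per_item  # per-item cap
        self._locks: defaultdict[str, asyncio.Lock] = defaultdict(asyncio.Lock)

    async def add(
        self,
        session_id: str,
        seen: dict[str, dict],
        cart: dict[str, int],
        item_id: str,
        quantity: int,
    ) -> None:
        # Write lock: one cart write at a time per session.
        async with self._locks[session_id]:
            record = seen.get(item_id)
            # Provenance: the item must be in the session's records.
            if record is None:
                raise GateRejected(f"{item_id} was never seen in this session")
            # Options hold: a family is added as one of its variants.
            if record.get("options"):
                raise GateRejected(f"{item_id} needs a variant choice")
            total = cart.get(item_id, 0) + quantity
            # Quantity cap, checked against what the cart already holds.
            if total > self.max_quantity_per_item:
                raise GateRejected(f"{item_id} exceeds the cap")
            await asyncio.sleep(0)  # stands in for the backend write
            cart[item_id] = total


async def demo() -> tuple[dict[str, int], int]:
    gates = CartGates(max_quantity_per_item=3)
    seen = {"tee": {"options": {"size": ["M"]}}, "tee-m": {}}
    cart: dict[str, int] = {}
    # Two concurrent adds of 2 against a cap of 3, plus a family and an unseen item.
    results = await asyncio.gather(
        gates.add("s1", seen, cart, "tee-m", 2),
        gates.add("s1", seen, cart, "tee-m", 2),
        gates.add("s1", seen, cart, "tee", 1),
        gates.add("s1", seen, cart, "hat", 1),
        return_exceptions=True,
    )
    return cart, sum(isinstance(r, GateRejected) for r in results)


print(asyncio.run(demo()))  # ({'tee-m': 2}, 3)
```

Holding the lock across both the check and the write matters here: without it, both adds of 2
would read an empty cart and pass the cap.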

Tests: `pytest shopping-agent/core/tests`.
